---
name: web-artifacts-builder
description: Suite of tools for creating elaborate, multi-component claude.ai HTML artifacts using modern frontend web technologies (React, Tailwind CSS, shadcn/ui). Use for complex artifacts requiring state management, routing, or shadcn/ui components - not for simple single-file HTML/JSX artifacts.
license: Complete terms in LICENSE.txt
---

# Web Artifacts Builder

To build a multi-component frontend artifact for claude.ai, follow these steps:
1. Initialize the frontend repo using `scripts/init-artifact.sh`
2. Develop your artifact by editing the generated code
3. Bundle all code into a single HTML file using `scripts/bundle-artifact.sh`
4. Share the artifact with the user
5. (Optional) Test the artifact
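
Steps 1 and 3 can be sketched as two small helpers: initialize once, then re-bundle after each round of edits. This is a minimal sketch, assuming the init script creates the project under the current directory and the bundling script runs from inside the project. The names `artifact_init` and `artifact_bundle` and their arguments are hypothetical.
```bash
# Hypothetical helpers. $1 = directory containing scripts/, $2 = project name.

# Step 1: scaffold the project (assumed to be created in the current directory).
artifact_init() {
  bash "$1/scripts/init-artifact.sh" "$2"
}

# Step 3: bundle from inside the project (assumed working directory).
# The parentheses run the body in a subshell, so the caller's directory is unchanged.
artifact_bundle() (
  skill_dir=$(cd "$1" && pwd) || exit 1  # absolute path stays valid after the next cd
  cd "$2" || exit 1
  bash "$skill_dir/scripts/bundle-artifact.sh"
)
```

For example, run `artifact_init . my-app` once, edit the code, then run `artifact_bundle . my-app` (`my-app` is a placeholder name).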

**Stack**: React 18 + TypeScript + Vite + Parcel (bundling) + Tailwind CSS + shadcn/ui

## Design & Style Guidelines

VERY IMPORTANT: To keep the artifact from looking like "AI slop", avoid excessive centered layouts, purple gradients, uniform rounded corners, and the Inter font.
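
A rough way to spot these habits is to count matching Tailwind classes and font names in the source. This is a minimal sketch; the helper names are hypothetical, and the patterns are an assumed, incomplete mapping from the guideline to class names.
```bash
# Hypothetical helper: count occurrences of extended regex $1 under path $2.
count_matches() {
  grep -rohE "$1" "$2" | wc -l | tr -d ' '
}

# Hypothetical helper: print one count per pattern (the patterns are assumptions).
style_report() {
  echo "centered: $(count_matches 'text-center|mx-auto' "$1")"
  echo "purple gradients: $(count_matches '(from|via|to)-(purple|violet)-[0-9]+' "$1")"
  echo "rounded: $(count_matches 'rounded-(lg|xl|2xl)' "$1")"
  # The trailing group skips longer words such as "setInterval".
  echo "Inter font: $(count_matches 'Inter([^a-zA-Z]|$)' "$1")"
}
```

Treat high counts as a prompt to review the design, not as a failure. Point the report at your own files, since the pre-installed components would add to the counts.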

## Quick Start

### Step 1: Initialize Project

Run the initialization script to create a new React project:
```bash
bash scripts/init-artifact.sh <project-name>
cd <project-name>
```

This creates a fully configured project with:
- ✅ React + TypeScript (via Vite)
- ✅ Tailwind CSS 3.4.1 with shadcn/ui theming system
- ✅ Path aliases (`@/`) configured
- ✅ 40+ shadcn/ui components pre-installed
- ✅ All Radix UI dependencies included
- ✅ Parcel configured for bundling (via `.parcelrc`)
- ✅ Node 18+ compatibility (auto-detects the Node version and pins a compatible Vite version)
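
If initialization fails, the Node 18+ requirement is a quick thing to rule out. This is a minimal sketch of a version check; `node_version_ok` is a hypothetical helper and is not the script's own detection logic.
```bash
# Hypothetical helper: succeeds if a version string like "v18.2.0" is Node 18 or newer.
node_version_ok() {
  major=${1#v}          # drop the leading "v"
  major=${major%%.*}    # keep only the digits before the first dot
  [ "$major" -ge 18 ] 2>/dev/null  # empty or non-numeric input also fails
}
```

For example: `node_version_ok "$(node --version)" || echo "Node 18+ required"`.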

### Step 2: Develop Your Artifact

Edit the generated files to build the artifact. Style it with Tailwind CSS classes, and import project modules through the `@/` path alias.
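
As a starting point, the sketch below writes a root component that combines React state, a Tailwind class, and a shadcn/ui component. It assumes the root component lives at `src/App.tsx` and the button at `@/components/ui/button` (common Vite and shadcn/ui defaults; check the generated project). The `write_app` helper is hypothetical.
```bash
# Hypothetical helper: overwrites $1/src/App.tsx (assumed root component path).
write_app() {
  mkdir -p "$1/src"
  # Quoting EOF stops the shell from expanding anything inside the TSX.
  cat > "$1/src/App.tsx" <<'EOF'
import { useState } from "react";
// Assumed location of the pre-installed shadcn/ui button.
import { Button } from "@/components/ui/button";

export default function App() {
  const [count, setCount] = useState(0);
  return (
    <main className="p-6">
      <Button onClick={() => setCount((c) => c + 1)}>
        Clicked {count} times
      </Button>
    </main>
  );
}
EOF
}
```

Run `write_app .` from the project root.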

### Step 3: Bundle to Single HTML File

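To bundle the React app into a single HTML artifact, run the bundling script from the project root (adjust the script path if `scripts/` lives outside the project):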
```bash
bash scripts/bundle-artifact.sh
```

This creates `bundle.html`, a self-contained file with all JavaScript, CSS, and dependencies inlined. You can share it directly in Claude conversations as an artifact.
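
To sanity-check that the bundle is self-contained, you can look for script and stylesheet tags that still point at separate files. This is a minimal heuristic sketch; `check_inlined` is a hypothetical helper.
```bash
# Hypothetical helper: returns 0 if no external script/stylesheet tags are found,
# 1 if some remain (they are printed), and 2 if the file is missing or empty.
check_inlined() {
  [ -s "$1" ] || { echo "missing or empty: $1" >&2; return 2; }
  if grep -noE '<script[^>]* src=[^>]*>|<link[^>]*stylesheet[^>]*>' "$1"; then
    return 1
  fi
}
```

Run `check_inlined bundle.html` after bundling. It can report false positives when inlined JavaScript contains such tags inside strings, and it does not check images or fonts.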

**Requirements**: Your project must have an `index.html` file in its root directory.

**What the script does**:
- Installs bundling dependencies (`parcel`, `@parcel/config-default`, `parcel-resolver-tspaths`, `html-inline`)
- Creates a `.parcelrc` config with path alias support
- Builds with Parcel (no source maps)
- Inlines all assets into a single HTML file using `html-inline`

### Step 4: Share Artifact with User

Share `bundle.html` in the conversation so the user can view it as an artifact.

### Step 5: Test or Visualize the Artifact (Optional)

Note: This step is optional. Perform it only if necessary or requested.

To test or visualize the artifact, use the available tools (including other Skills or built-in tools like Playwright or Puppeteer). Avoid testing upfront, since it delays when the user can see the finished artifact. Instead, present the artifact first and test afterward if requested or if issues arise.
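
If a visual check is needed, a screenshot through the Playwright CLI is one lightweight option. This is a minimal sketch, assuming Playwright and a browser are installed and the app mounts into an element with `id="root"`. The `screenshot_bundle` helper is hypothetical.
```bash
# Hypothetical helper: $1 = path to the bundled HTML file, $2 = output PNG.
screenshot_bundle() {
  # file:// URLs need an absolute path.
  dir=$(cd "$(dirname "$1")" && pwd) || return 1
  # Wait until React renders a child into #root (assumed mount point).
  npx playwright screenshot --full-page --wait-for-selector '#root > *' \
    "file://$dir/$(basename "$1")" "$2"
}
```

For example: `screenshot_bundle bundle.html preview.png`.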

## Reference

- **shadcn/ui components**: https://ui.shadcn.com/docs/components